# matters/ — portfolio data

This folder holds the portfolio in two layers:

- **`_log.yaml`**: the ledger. One row per matter. Parseable by skills. Source of truth for rollups.
- **`[matter-slug]/`**: per-matter detail. Narrative and history. Where humans read and edit.

## Layout

```
matters/
├── _log.yaml                  # ledger (all matters, including closed)
├── _README.md                 # this file
└── [matter-slug]/
    ├── matter.md              # narrative intake + theory + posture
    └── history.md             # append-only event log
```
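
This layout implies an invariant: every ledger row has a folder, every folder has a ledger row, and each folder holds both files. A minimal sketch of that check, assuming the slugs have already been read out of `_log.yaml` into a set. The `check_layout` helper and its messages are hypothetical, not part of any skill.

```python
from pathlib import Path

# The two files the layout lists for each matter folder.
REQUIRED_FILES = ("matter.md", "history.md")


# Hypothetical helper. Assumes ledger_slugs was parsed from _log.yaml elsewhere.
def check_layout(root: Path, ledger_slugs: set[str]) -> list[str]:
    """Return a sorted list of mismatches between the ledger and the folders."""
    # Directories only, so _log.yaml and _README.md are skipped.
    folders = {p.name for p in root.iterdir() if p.is_dir()}
    problems = [f"{s}: in ledger, no folder" for s in ledger_slugs - folders]
    problems += [f"{s}: folder, not in ledger" for s in folders - ledger_slugs]
    for slug in folders:
        for name in REQUIRED_FILES:
            if not (root / slug / name).is_file():
                problems.append(f"{slug}: missing {name}")
    return sorted(problems)
```

An empty list means the ledger and the folders agree.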

## Slug conventions

Lowercase, hyphen-separated, year at the end. Examples:

- `acme-v-us-2026`
- `ftc-inquiry-2026`
- `employment-smith-2026`

The year keeps the slug distinct if a similar matter arises in a later year, so existing slugs don't need renaming. The folder name matches the slug exactly.
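
The convention can be written as a pattern. A minimal sketch, assuming a four-digit year and that digits are allowed in the name segments (neither is spelled out in the rule). `is_valid_slug` is a hypothetical helper.

```python
import re

# Assumptions: name segments may contain digits; the year is four digits.
SLUG = re.compile(r"[a-z0-9]+(?:-[a-z0-9]+)*-[0-9]{4}")


# Hypothetical helper.
def is_valid_slug(slug: str) -> bool:
    """True if slug is lowercase, hyphen-separated, and ends in a year."""
    return SLUG.fullmatch(slug) is not None


print(is_valid_slug("acme-v-us-2026"))  # True
print(is_valid_slug("Acme_v_US"))       # False
```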

## Who writes what

| File | Written by | Edit directly? |
|---|---|---|
| `_log.yaml` | `/matter-intake`, `/matter-update`, `/matter-close` | Yes, but reflect the change in the matter's `history.md` |
| `matter.md` | `/matter-intake` creates; `/matter-close` appends | Yes, for evolving theory / posture notes |
| `history.md` | `/matter-intake` seeds; `/matter-update` and `/matter-close` append | Append-only in practice; treat past entries as the record |
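
One way to test the append-only rule for `history.md` is a suffix check: the file keeps its most recent entry at the top, below the header that ends in a `---` line, so the old entries must survive unchanged at the end of the new text. A minimal sketch, assuming that a prior copy is available to compare against (for example, from version control). `is_append_only` and the entry text are hypothetical.

```python
# Hypothetical helper. New entries are added at the top, below the header's --- line.
def is_append_only(old: str, new: str) -> bool:
    """True if new keeps the header and all of old's entries intact and only adds text above them."""
    old_header, _, old_entries = old.partition("---\n")
    new_header, _, new_entries = new.partition("---\n")
    return new_header == old_header and new_entries.endswith(old_entries)


# Illustrative entry text, not the format the skills write.
header = "header\n---\n"
before = header + "entry 1\n"
print(is_append_only(before, header + "entry 2\nentry 1\n"))  # True
print(is_append_only(before, header + "entry 1, edited\n"))   # False
```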

## Closed matters

Closed matters stay in this folder. Don't delete them. `/portfolio-status` excludes them from active rollups by default; `/portfolio-status --all` includes them. Closed matters are the training set for portfolio judgment.
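
Closed matters are hidden when the ledger is read, not removed from it. A minimal sketch of that behavior, with ledger rows parsed to dicts; `/matter-close` sets `status: closed` on a closed matter's row. `rollup` is hypothetical; this is not the `/portfolio-status` implementation.

```python
# Hypothetical helper. /matter-close writes status: closed to _log.yaml.
def rollup(rows: list[dict], include_closed: bool = False) -> list[dict]:
    """Return the rows to report; include_closed plays the role of --all."""
    return [r for r in rows if include_closed or r["status"] != "closed"]


# Illustrative rows, showing only the status field.
ledger = [
    {"status": "active"},  # acme-v-us-2026
    {"status": "closed"},  # ftc-inquiry-2026
]
print(len(rollup(ledger)))                       # 1
print(len(rollup(ledger, include_closed=True)))  # 2
```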

## Corrections

If a past history entry was wrong, don't edit it. Append a new entry that references and corrects it. The record of the correction is as important as the correction itself.
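
A minimal sketch of a correction entry. Entries in `history.md` start with a `## [YYYY-MM-DD] — ...` heading, most recent at top. `append_correction` is hypothetical.

```python
from datetime import date
from pathlib import Path


# Hypothetical helper.
def append_correction(history: Path, today: date, corrects: date, note: str) -> None:
    """Add an entry that cites the wrong one by date and states the fix."""
    heading = f"## {today.isoformat()} — Correction to {corrects.isoformat()} entry"
    text = history.read_text(encoding="utf-8")
    # Insert above the first entry (most recent at top), leaving earlier entries untouched.
    first = text.index("\n## ") + 1
    history.write_text(
        f"{text[:first]}{heading}\n\n{note}\n\n{text[first:]}", encoding="utf-8"
    )
```

The wrong entry and its correction both remain in the file, so a later reader can see what was first recorded and when it was corrected.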
